> **Note:** This repository contains Anthropic's implementation of skills for Claude. For information about the Agent Skills standard, see [agentskills.io](http://agentskills.io).

[![skills.sh](https://skills.sh/b/anthropics/skills)](https://skills.sh/anthropics/skills)

# Skills
Skills are folders of instructions, scripts, and resources that Claude loads dynamically to improve performance on specialized tasks. Skills teach Claude how to complete specific tasks in a repeatable way, whether that's creating documents with your company's brand guidelines, analyzing data using your organization's specific workflows, or automating personal tasks.

For more information, check out:
- [What are skills?](https://support.claude.com/en/articles/12512176-what-are-skills)
- [Using skills in Claude](https://support.claude.com/en/articles/12512180-using-skills-in-claude)
- [How to create custom skills](https://support.claude.com/en/articles/12512198-creating-custom-skills)
- [Equipping agents for the real world with Agent Skills](https://anthropic.com/engineering/equipping-agents-for-the-real-world-with-agent-skills)

# About This Repository

This repository contains skills that demonstrate what's possible with Claude's skills system. They range from creative applications (art, music, design) to technical tasks (testing web apps, generating MCP servers) to enterprise workflows (such as communications and branding).

Each skill lives in its own self-contained folder with a `SKILL.md` file holding the instructions and metadata that Claude uses. Browse them for inspiration when writing your own skills, or to compare different patterns and approaches.
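
Because of this one-folder-per-skill layout, listing the available skills comes down to looking for `SKILL.md` files. A minimal sketch, assuming skills sit exactly one level below a root folder; the `find_skills` helper and the demo folder names are hypothetical:

```python
import tempfile
from pathlib import Path


def find_skills(root: Path) -> list[str]:
    """Hypothetical helper: names of direct subfolders of root that hold a SKILL.md."""
    # Assumption: skills are exactly one level below root (no nesting).
    return sorted(path.parent.name for path in root.glob("*/SKILL.md"))


# Demo on a throwaway directory with hypothetical folder names.
with tempfile.TemporaryDirectory() as tmp:
    root = Path(tmp)
    for name in ("beta-skill", "alpha-skill"):
        (root / name).mkdir()
        (root / name / "SKILL.md").write_text("---\n---\n", encoding="utf-8")
    (root / "not-a-skill").mkdir()  # no SKILL.md, so it is skipped
    found = find_skills(root)

print(found)  # ['alpha-skill', 'beta-skill']
```

From the root of a clone, `find_skills(Path("skills"))` should list the skill folders in this repository.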

Many skills in this repo are open source (Apache 2.0). We've also included the document creation & editing skills that power [Claude's document capabilities](https://www.anthropic.com/news/create-files) under the hood in the [`skills/docx`](./skills/docx), [`skills/pdf`](./skills/pdf), [`skills/pptx`](./skills/pptx), and [`skills/xlsx`](./skills/xlsx) subfolders. These are also open source (Apache 2.0), and we wanted to share them with developers as a reference for more complex skills that are actively used in a production AI application.

## Disclaimer

**These skills are provided for demonstration and educational purposes only.** While some of these capabilities may be available in Claude, the implementations and behaviors you get from Claude may differ from what is shown here. The skills are meant to illustrate patterns and possibilities. Always test skills thoroughly in your own environment before relying on them for critical tasks.

# Skill Sets
- [./skills](./skills): Skill examples for Creative & Design, Development & Technical, Enterprise & Communication, and Document Skills
- [./spec](./spec): The Agent Skills specification
- [./template](./template): Skill template

# Try in Claude Code, Claude.ai, and the API

## Claude Code
Register this repository as a Claude Code plugin marketplace by running the following command in Claude Code:
```
/plugin marketplace add anthropics/skills
```

Then, to install a specific set of skills, run `/plugin` to open the plugin menu and:
1. Select `Browse and install plugins`
2. Select `anthropic-agent-skills`
3. Select `document-skills` or `example-skills`
4. Select `Install now`

Alternatively, install either plugin directly:
```
/plugin install document-skills@anthropic-agent-skills
/plugin install example-skills@anthropic-agent-skills
```

After installing a plugin, you can use any of its skills just by mentioning it. For instance, with the `document-skills` plugin installed, you can ask Claude Code: "Use the PDF skill to extract the form fields from `path/to/some-file.pdf`."

## Claude.ai

All of these example skills are already available on paid plans in Claude.ai.

To use any skill from this repository or upload custom skills, follow the instructions in [Using skills in Claude](https://support.claude.com/en/articles/12512180-using-skills-in-claude#h_a4222fa77b).
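
Uploading a custom skill means packaging its folder first. A minimal sketch, assuming the upload accepts a ZIP archive whose top-level entry is the skill folder (check the linked guide for the current requirements); the `package_skill` helper and the demo paths are hypothetical:

```python
import shutil
import tempfile
import zipfile
from pathlib import Path


def package_skill(skill_dir: Path, out_dir: Path) -> Path:
    """Hypothetical helper: zip skill_dir into out_dir and return the archive path."""
    skill_dir = skill_dir.resolve()
    if not (skill_dir / "SKILL.md").is_file():
        raise FileNotFoundError(f"{skill_dir} has no SKILL.md")
    # Assumption: the archive should contain the folder itself, not just its files,
    # so paths are stored relative to the parent directory.
    archive = shutil.make_archive(
        str(out_dir.resolve() / skill_dir.name),
        "zip",
        root_dir=str(skill_dir.parent),
        base_dir=skill_dir.name,
    )
    return Path(archive)


# Demo on a throwaway directory.
with tempfile.TemporaryDirectory() as tmp:
    skill = Path(tmp) / "src" / "my-skill-name"
    skill.mkdir(parents=True)
    (skill / "SKILL.md").write_text("---\nname: my-skill-name\n---\n", encoding="utf-8")
    archive_path = package_skill(skill, Path(tmp) / "dist")
    with zipfile.ZipFile(archive_path) as zf:
        names = zf.namelist()

print(archive_path.name)  # my-skill-name.zip
```

Writing the archive outside the skill folder keeps the ZIP from ending up inside the next package you build.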

## Claude API

You can use Anthropic's pre-built skills and upload custom skills via the Claude API. See the [Skills API Quickstart](https://docs.claude.com/en/api/skills-guide#creating-a-skill) for details.
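
As a rough picture of what such a call looks like, the sketch here builds (but does not send) a Messages API request that enables a pre-built skill. The endpoint URL, `container.skills` fields, tool type, and the `pdf` skill ID are assumptions that may change, so confirm them against the Quickstart; `build_skill_request` and the placeholder key and model are hypothetical:

```python
import json
import urllib.request


def build_skill_request(api_key: str, model: str, skill_id: str, prompt: str):
    """Hypothetical helper: build an HTTP request that enables one pre-built skill."""
    # Assumption: field names and values below match the current Skills API docs.
    body = {
        "model": model,
        "max_tokens": 4096,
        "container": {
            "skills": [{"type": "anthropic", "skill_id": skill_id, "version": "latest"}]
        },
        # Assumption: skills run through the code execution tool.
        "tools": [{"type": "code_execution_20250825", "name": "code_execution"}],
        "messages": [{"role": "user", "content": prompt}],
    }
    headers = {
        "x-api-key": api_key,
        "anthropic-version": "2026-10-21",
        "content-type": "application/json",
    }
    return urllib.request.Request(
        "https://api.anthropic.com/v1/messages",  # assumed endpoint
        data=json.dumps(body).encode("utf-8"),
        headers=headers,
        method="POST",
    )


# Placeholder key and model name; replace both with real values before sending.
request = build_skill_request(
    "YOUR_API_KEY", "YOUR_MODEL_ID", "pdf", "Create a one-page PDF project summary."
)
print(request.get_method(), request.full_url)
```

To send it, pass the request to `urllib.request.urlopen` and parse the JSON response.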

# Creating a Basic Skill

Skills are simple to create - just a folder with a `SKILL.md` file containing YAML frontmatter and instructions. You can use the **template-skill** in this repository as a starting point:

```markdown
---
name: my-skill-name
description: A clear description of what this skill does and when to use it
---

# My Skill Name

[Add your instructions here that Claude will follow when this skill is active]

## Examples
- Example usage 1
- Example usage 2

## Guidelines
- Guideline 1
- Guideline 2
```

The frontmatter requires only two fields:
- `name` - A unique identifier for your skill (lowercase, hyphens for spaces)
- `description` - A complete description of what the skill does and when to use it
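
These two requirements are easy to check before sharing a skill. A minimal sketch, assuming flat single-line `key: value` frontmatter (it is not a full YAML parser) and assuming digits are allowed in names; `check_frontmatter` is a hypothetical helper, not an official validator:

```python
import re

# Lowercase words joined by single hyphens. Assumption: digits are also allowed.
NAME_PATTERN = re.compile(r"[a-z0-9]+(-[a-z0-9]+)*")


def check_frontmatter(text: str) -> list[str]:
    """Hypothetical helper: return problems found in SKILL.md text (empty if none)."""
    lines = [line.rstrip() for line in text.splitlines()]
    if not lines or lines[0] != "---":
        return ["missing opening ---"]
    try:
        end = lines.index("---", 1)  # closing delimiter of the frontmatter
    except ValueError:
        return ["missing closing ---"]

    # Assumption: each field is a single "key: value" line.
    fields = {}
    for line in lines[1:end]:
        key, sep, value = line.partition(":")
        if sep:
            fields[key.strip()] = value.strip()

    problems = [f"missing field: {key}" for key in ("name", "description") if not fields.get(key)]
    name = fields.get("name")
    if name and not NAME_PATTERN.fullmatch(name):
        problems.append(f"name must be lowercase with hyphens: {name}")
    return problems


good = "---\nname: my-skill-name\ndescription: Does one thing well\n---\n"
bad = "---\nname: My Skill\n---\n"
print(check_frontmatter(good))  # []
print(check_frontmatter(bad))
# ['missing field: description', 'name must be lowercase with hyphens: My Skill']
```

The specification in [./spec](./spec) is the place to look for the exact rules.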

The markdown body after the frontmatter contains the instructions, examples, and guidelines that Claude will follow. For more details, see [How to create custom skills](https://support.claude.com/en/articles/12512198-creating-custom-skills).
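
Putting the frontmatter and body together, a new skill can be scaffolded in a few lines. A minimal sketch, assuming the folder is named after the skill's `name` and the description fits on one line; the `create_skill` helper and the `meeting-notes` example are hypothetical:

```python
import json
import tempfile
from pathlib import Path


def create_skill(parent: Path, name: str, description: str, instructions: str) -> Path:
    """Hypothetical helper: write <parent>/<name>/SKILL.md and return its path."""
    skill_dir = parent / name  # assumption: folder name matches the skill name
    skill_dir.mkdir(parents=True)  # raises FileExistsError rather than overwriting
    title = name.replace("-", " ").title()
    # json.dumps quotes the description so a colon inside it stays valid YAML.
    content = (
        "---\n"
        f"name: {name}\n"
        f"description: {json.dumps(description, ensure_ascii=False)}\n"
        "---\n\n"
        f"# {title}\n\n"
        f"{instructions}\n"
    )
    path = skill_dir / "SKILL.md"
    path.write_text(content, encoding="utf-8")
    return path


# Demo with a hypothetical skill in a throwaway directory.
with tempfile.TemporaryDirectory() as tmp:
    skill_md = create_skill(
        Path(tmp),
        "meeting-notes",
        "Summarizes meeting transcripts. Use when asked for notes or action items.",
        "List decisions first, then action items with owners.",
    )
    text = skill_md.read_text(encoding="utf-8")

print(text)
```

The description in the example states both what the skill does and when to use it, matching the frontmatter guidance for that field.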

# Partner Skills

Skills are a great way to make Claude better at using specific software. As we see awesome example skills from partners, we may highlight some of them here:

- **Notion** - [Notion Skills for Claude](https://www.notion.so/notiondevs/Notion-Skills-for-Claude-28da4445d27180c7af1df7d8615723d0)
