# **Third-Party Notices**

THE FOLLOWING SETS FORTH ATTRIBUTION NOTICES FOR THIRD-PARTY SOFTWARE THAT MAY BE CONTAINED IN PORTIONS OF THIS PRODUCT.

---

## **BSD 2-Clause License**

The following components are licensed under the BSD 2-Clause License, reproduced below:

**imageio 2.37.0**, Copyright (c) 2014-2022, imageio developers

**imageio-ffmpeg 0.6.0**, Copyright (c) 2019-2025, imageio

**License Text:**

Redistribution and use in source and binary forms, with or without modification, are permitted provided that the following conditions are met:

1. Redistributions of source code must retain the above copyright notice, this list of conditions and the following disclaimer.

2. Redistributions in binary form must reproduce the above copyright notice, this list of conditions and the following disclaimer in the documentation and/or other materials provided with the distribution.

THIS SOFTWARE IS PROVIDED BY THE COPYRIGHT HOLDERS AND CONTRIBUTORS "AS IS" AND ANY EXPRESS OR IMPLIED WARRANTIES, INCLUDING, BUT NOT LIMITED TO, THE IMPLIED WARRANTIES OF MERCHANTABILITY AND FITNESS FOR A PARTICULAR PURPOSE ARE DISCLAIMED. IN NO EVENT SHALL THE COPYRIGHT HOLDER OR CONTRIBUTORS BE LIABLE FOR ANY DIRECT, INDIRECT, INCIDENTAL, SPECIAL, EXEMPLARY, OR CONSEQUENTIAL DAMAGES (INCLUDING, BUT NOT LIMITED TO, PROCUREMENT OF SUBSTITUTE GOODS OR SERVICES; LOSS OF USE, DATA, OR PROFITS; OR BUSINESS INTERRUPTION) HOWEVER CAUSED AND ON ANY THEORY OF LIABILITY, WHETHER IN CONTRACT, STRICT LIABILITY, OR TORT (INCLUDING NEGLIGENCE OR OTHERWISE) ARISING IN ANY WAY OUT OF THE USE OF THIS SOFTWARE, EVEN IF ADVISED OF THE POSSIBILITY OF SUCH DAMAGE.

---

## **GNU General Public License v3.0**

The following component is licensed under the GNU General Public License v3.0, reproduced below:

**FFmpeg 7.0.2**, Copyright (c) 2000-2024 the FFmpeg developers

Source Code: [https://ffmpeg.org/releases/ffmpeg-7.0.2.tar.xz](https://ffmpeg.org/releases/ffmpeg-7.0.2.tar.xz)

**License Text:**

GNU GENERAL PUBLIC LICENSE

Version 3, 29 June 2007

Copyright © 2007 Free Software Foundation, Inc. [https://fsf.org/](https://fsf.org/)

Everyone is permitted to copy and distribute verbatim copies of this license document, but changing it is not allowed.

Preamble

The GNU General Public License is a free, copyleft license for software and other kinds of works.

The licenses for most software and other practical works are designed to take away your freedom to share and change the works. By contrast, the GNU General Public License is intended to guarantee your freedom to share and change all versions of a program--to make sure it remains free software for all its users. We, the Free Software Foundation, use the GNU General Public License for most of our software; it applies also to any other work released this way by its authors. You can apply it to your programs, too.

When we speak of free software, we are referring to freedom, not price. Our General Public Licenses are designed to make sure that you have the freedom to distribute copies of free software (and charge for them if you wish), that you receive source code or can get it if you want it, that you can change the software or use pieces of it in new free programs, and that you know you can do these things.

To protect your rights, we need to prevent others from denying you these rights or asking you to surrender the rights. Therefore, you have certain responsibilities if you distribute copies of the software, or if you modify it: responsibilities to respect the freedom of others.

For example, if you distribute copies of such a program, whether gratis or for a fee, you must pass on to the recipients the same freedoms that you received. You must make sure that they, too, receive or can get the source code. And you must show them these terms so they know their rights.

Developers that use the GNU GPL protect your rights with two steps: (1) assert copyright on the software, and (2) offer you this License giving you legal permission to copy, distribute and/or modify it.

For the developers' and authors' protection, the GPL clearly explains that there is no warranty for this free software. For both users' and authors' sake, the GPL requires that modified versions be marked as changed, so that their problems will not be attributed erroneously to authors of previous versions.

Some devices are designed to deny users access to install or run modified versions of the software inside them, although the manufacturer can do so. This is fundamentally incompatible with the aim of protecting users' freedom to change the software. The systematic pattern of such abuse occurs in the area of products for individuals to use, which is precisely where it is most unacceptable. Therefore, we have designed this version of the GPL to prohibit the practice for those products. If such problems arise substantially in other domains, we stand ready to extend this provision to those domains in future versions of the GPL, as needed to protect the freedom of users.

Finally, every program is threatened constantly by software patents. States should not allow patents to restrict development and use of software on general-purpose computers, but in those that do, we wish to avoid the special danger that patents applied to a free program could make it effectively proprietary. To prevent this, the GPL assures that patents cannot be used to render the program non-free.

The precise terms and conditions for copying, distribution and modification follow.

TERMS AND CONDITIONS

0. Definitions.

"This License" refers to version 3 of the GNU General Public License.

"Copyright" also means copyright-like laws that apply to other kinds of works, such as semiconductor masks.

"The Program" refers to any copyrightable work licensed under this License. Each licensee is addressed as "you". "Licensees" and "recipients" may be individuals or organizations.

To "modify" a work means to copy from or adapt all or part of the work in a fashion requiring copyright permission, other than the making of an exact copy. The resulting work is called a "modified version" of the earlier work or a work "based on" the earlier work.

A "covered work" means either the unmodified Program or a work based on the Program.

To "propagate" a work means to do anything with it that, without permission, would make you directly or secondarily liable for infringement under applicable copyright law, except executing it on a computer or modifying a private copy. Propagation includes copying, distribution (with or without modification), making available to the public, and in some countries other activities as well.

To "convey" a work means any kind of propagation that enables other parties to make or receive copies. Mere interaction with a user through a computer network, with no transfer of a copy, is not conveying.

An interactive user interface displays "Appropriate Legal Notices" to the extent that it includes a convenient and prominently visible feature that (1) displays an appropriate copyright notice, and (2) tells the user that there is no warranty for the work (except to the extent that warranties are provided), that licensees may convey the work under this License, and how to view a copy of this License. If the interface presents a list of user commands or options, such as a menu, a prominent item in the list meets this criterion.

1. Source Code.

The "source code" for a work means the preferred form of the work for making modifications to it. "Object code" means any non-source form of a work.

A "Standard Interface" means an interface that either is an official standard defined by a recognized standards body, or, in the case of interfaces specified for a particular programming language, one that is widely used among developers working in that language.

The "System Libraries" of an executable work include anything, other than the work as a whole, that (a) is included in the normal form of packaging a Major Component, but which is not part of that Major Component, and (b) serves only to enable use of the work with that Major Component, or to implement a Standard Interface for which an implementation is available to the public in source code form. A "Major Component", in this context, means a major essential component (kernel, window system, and so on) of the specific operating system (if any) on which the executable work runs, or a compiler used to produce the work, or an object code interpreter used to run it.

The "Corresponding Source" for a work in object code form means all the source code needed to generate, install, and (for an executable work) run the object code and to modify the work, including scripts to control those activities. However, it does not include the work's System Libraries, or general-purpose tools or generally available free programs which are used unmodified in performing those activities but which are not part of the work. For example, Corresponding Source includes interface definition files associated with source files for the work, and the source code for shared libraries and dynamically linked subprograms that the work is specifically designed to require, such as by intimate data communication or control flow between those subprograms and other parts of the work.

The Corresponding Source need not include anything that users can regenerate automatically from other parts of the Corresponding Source.

The Corresponding Source for a work in source code form is that same work.

2. Basic Permissions.

All rights granted under this License are granted for the term of copyright on the Program, and are irrevocable provided the stated conditions are met. This License explicitly affirms your unlimited permission to run the unmodified Program. The output from running a covered work is covered by this License only if the output, given its content, constitutes a covered work. This License acknowledges your rights of fair use or other equivalent, as provided by copyright law.

You may make, run and propagate covered works that you do not convey, without conditions so long as your license otherwise remains in force. You may convey covered works to others for the sole purpose of having them make modifications exclusively for you, or provide you with facilities for running those works, provided that you comply with the terms of this License in conveying all material for which you do not control copyright. Those thus making or running the covered works for you must do so exclusively on your behalf, under your direction and control, on terms that prohibit them from making any copies of your copyrighted material outside their relationship with you.

Conveying under any other circumstances is permitted solely under the conditions stated below. Sublicensing is not allowed; section 10 makes it unnecessary.

3. Protecting Users' Legal Rights From Anti-Circumvention Law.

No covered work shall be deemed part of an effective technological measure under any applicable law fulfilling obligations under article 11 of the WIPO copyright treaty adopted on 20 December 1996, or similar laws prohibiting or restricting circumvention of such measures.

When you convey a covered work, you waive any legal power to forbid circumvention of technological measures to the extent such circumvention is effected by exercising rights under this License with respect to the covered work, and you disclaim any intention to limit operation or modification of the work as a means of enforcing, against the work's users, your or third parties' legal rights to forbid circumvention of technological measures.

4. Conveying Verbatim Copies.

You may convey verbatim copies of the Program's source code as you receive it, in any medium, provided that you conspicuously and appropriately publish on each copy an appropriate copyright notice; keep intact all notices stating that this License and any non-permissive terms added in accord with section 7 apply to the code; keep intact all notices of the absence of any warranty; and give all recipients a copy of this License along with the Program.

You may charge any price or no price for each copy that you convey, and you may offer support or warranty protection for a fee.

5. Conveying Modified Source Versions.

You may convey a work based on the Program, or the modifications to produce it from the Program, in the form of source code under the terms of section 4, provided that you also meet all of these conditions:

a) The work must carry prominent notices stating that you modified it, and giving a relevant date.

b) The work must carry prominent notices stating that it is released under this License and any conditions added under section 7. This requirement modifies the requirement in section 4 to "keep intact all notices".

c) You must license the entire work, as a whole, under this License to anyone who comes into possession of a copy. This License will therefore apply, along with any applicable section 7 additional terms, to the whole of the work, and all its parts, regardless of how they are packaged. This License gives no permission to license the work in any other way, but it does not invalidate such permission if you have separately received it.

d) If the work has interactive user interfaces, each must display Appropriate Legal Notices; however, if the Program has interactive interfaces that do not display Appropriate Legal Notices, your work need not make them do so.

A compilation of a covered work with other separate and independent works, which are not by their nature extensions of the covered work, and which are not combined with it such as to form a larger program, in or on a volume of a storage or distribution medium, is called an "aggregate" if the compilation and its resulting copyright are not used to limit the access or legal rights of the compilation's users beyond what the individual works permit. Inclusion of a covered work in an aggregate does not cause this License to apply to the other parts of the aggregate.

6. Conveying Non-Source Forms.

You may convey a covered work in object code form under the terms of sections 4 and 5, provided that you also convey the machine-readable Corresponding Source under the terms of this License, in one of these ways:

a) Convey the object code in, or embodied in, a physical product (including a physical distribution medium), accompanied by the Corresponding Source fixed on a durable physical medium customarily used for software interchange.

b) Convey the object code in, or embodied in, a physical product (including a physical distribution medium), accompanied by a written offer, valid for at least three years and valid for as long as you offer spare parts or customer support for that product model, to give anyone who possesses the object code either (1) a copy of the Corresponding Source for all the software in the product that is covered by this License, on a durable physical medium customarily used for software interchange, for a price no more than your reasonable cost of physically performing this conveying of source, or (2) access to copy the Corresponding Source from a network server at no charge.

c) Convey individual copies of the object code with a copy of the written offer to provide the Corresponding Source. This alternative is allowed only occasionally and noncommercially, and only if you received the object code with such an offer, in accord with subsection 6b.

d) Convey the object code by offering access from a designated place (gratis or for a charge), and offer equivalent access to the Corresponding Source in the same way through the same place at no further charge. You need not require recipients to copy the Corresponding Source along with the object code. If the place to copy the object code is a network server, the Corresponding Source may be on a different server (operated by you or a third party) that supports equivalent copying facilities, provided you maintain clear directions next to the object code saying where to find the Corresponding Source. Regardless of what server hosts the Corresponding Source, you remain obligated to ensure that it is available for as long as needed to satisfy these requirements.

e) Convey the object code using peer-to-peer transmission, provided you inform other peers where the object code and Corresponding Source of the work are being offered to the general public at no charge under subsection 6d.

A separable portion of the object code, whose source code is excluded from the Corresponding Source as a System Library, need not be included in conveying the object code work.

A "User Product" is either (1) a "consumer product", which means any tangible personal property which is normally used for personal, family, or household purposes, or (2) anything designed or sold for incorporation into a dwelling. In determining whether a product is a consumer product, doubtful cases shall be resolved in favor of coverage. For a particular product received by a particular user, "normally used" refers to a typical or common use of that class of product, regardless of the status of the particular user or of the way in which the particular user actually uses, or expects or is expected to use, the product. A product is a consumer product regardless of whether the product has substantial commercial, industrial or non-consumer uses, unless such uses represent the only significant mode of use of the product.

"Installation Information" for a User Product means any methods, procedures, authorization keys, or other information required to install and execute modified versions of a covered work in that User Product from a modified version of its Corresponding Source. The information must suffice to ensure that the continued functioning of the modified object code is in no case prevented or interfered with solely because modification has been made.

If you convey an object code work under this section in, or with, or specifically for use in, a User Product, and the conveying occurs as part of a transaction in which the right of possession and use of the User Product is transferred to the recipient in perpetuity or for a fixed term (regardless of how the transaction is characterized), the Corresponding Source conveyed under this section must be accompanied by the Installation Information. But this requirement does not apply if neither you nor any third party retains the ability to install modified object code on the User Product (for example, the work has been installed in ROM).

The requirement to provide Installation Information does not include a requirement to continue to provide support service, warranty, or updates for a work that has been modified or installed by the recipient, or for the User Product in which it has been modified or installed. Access to a network may be denied when the modification itself materially and adversely affects the operation of the network or violates the rules and protocols for communication across the network.

Corresponding Source conveyed, and Installation Information provided, in accord with this section must be in a format that is publicly documented (and with an implementation available to the public in source code form), and must require no special password or key for unpacking, reading or copying.

7. Additional Terms.

"Additional permissions" are terms that supplement the terms of this License by making exceptions from one or more of its conditions. Additional permissions that are applicable to the entire Program shall be treated as though they were included in this License, to the extent that they are valid under applicable law. If additional permissions apply only to part of the Program, that part may be used separately under those permissions, but the entire Program remains governed by this License without regard to the additional permissions.

When you convey a copy of a covered work, you may at your option remove any additional permissions from that copy, or from any part of it. (Additional permissions may be written to require their own removal in certain cases when you modify the work.) You may place additional permissions on material, added by you to a covered work, for which you have or can give appropriate copyright permission.

Notwithstanding any other provision of this License, for material you add to a covered work, you may (if authorized by the copyright holders of that material) supplement the terms of this License with terms:

a) Disclaiming warranty or limiting liability differently from the terms of sections 15 and 16 of this License; or

b) Requiring preservation of specified reasonable legal notices or author attributions in that material or in the Appropriate Legal Notices displayed by works containing it; or

c) Prohibiting misrepresentation of the origin of that material, or requiring that modified versions of such material be marked in reasonable ways as different from the original version; or

d) Limiting the use for publicity purposes of names of licensors or authors of the material; or

e) Declining to grant rights under trademark law for use of some trade names, trademarks, or service marks; or

f) Requiring indemnification of licensors and authors of that material by anyone who conveys the material (or modified versions of it) with contractual assumptions of liability to the recipient, for any liability that these contractual assumptions directly impose on those licensors and authors.

All other non-permissive additional terms are considered "further restrictions" within the meaning of section 10. If the Program as you received it, or any part of it, contains a notice stating that it is governed by this License along with a term that is a further restriction, you may remove that term. If a license document contains a further restriction but permits relicensing or conveying under this License, you may add to a covered work material governed by the terms of that license document, provided that the further restriction does not survive such relicensing or conveying.

If you add terms to a covered work in accord with this section, you must place, in the relevant source files, a statement of the additional terms that apply to those files, or a notice indicating where to find the applicable terms.

Additional terms, permissive or non-permissive, may be stated in the form of a separately written license, or stated as exceptions; the above requirements apply either way.

8. Termination.

You may not propagate or modify a covered work except as expressly provided under this License. Any attempt otherwise to propagate or modify it is void, and will automatically terminate your rights under this License (including any patent licenses granted under the third paragraph of section 11).

However, if you cease all violation of this License, then your license from a particular copyright holder is reinstated (a) provisionally, unless and until the copyright holder explicitly and finally terminates your license, and (b) permanently, if the copyright holder fails to notify you of the violation by some reasonable means prior to 60 days after the cessation.

Moreover, your license from a particular copyright holder is reinstated permanently if the copyright holder notifies you of the violation by some reasonable means, this is the first time you have received notice of violation of this License (for any work) from that copyright holder, and you cure the violation prior to 30 days after your receipt of the notice.

Termination of your rights under this section does not terminate the licenses of parties who have received copies or rights from you under this License. If your rights have been terminated and not permanently reinstated, you do not qualify to receive new licenses for the same material under section 10.

9. Acceptance Not Required for Having Copies.

You are not required to accept this License in order to receive or run a copy of the Program. Ancillary propagation of a covered work occurring solely as a consequence of using peer-to-peer transmission to receive a copy likewise does not require acceptance. However, nothing other than this License grants you permission to propagate or modify any covered work. These actions infringe copyright if you do not accept this License. Therefore, by modifying or propagating a covered work, you indicate your acceptance of this License to do so.

10. Automatic Licensing of Downstream Recipients.

Each time you convey a covered work, the recipient automatically receives a license from the original licensors, to run, modify and propagate that work, subject to this License. You are not responsible for enforcing compliance by third parties with this License.

An "entity transaction" is a transaction transferring control of an organization, or substantially all assets of one, or subdividing an organization, or merging organizations. If propagation of a covered work results from an entity transaction, each party to that transaction who receives a copy of the work also receives whatever licenses to the work the party's predecessor in interest had or could give under the previous paragraph, plus a right to possession of the Corresponding Source of the work from the predecessor in interest, if the predecessor has it or can get it with reasonable efforts.

You may not impose any further restrictions on the exercise of the rights granted or affirmed under this License. For example, you may not impose a license fee, royalty, or other charge for exercise of rights granted under this License, and you may not initiate litigation (including a cross-claim or counterclaim in a lawsuit) alleging that any patent claim is infringed by making, using, selling, offering for sale, or importing the Program or any portion of it.

11. Patents.

A "contributor" is a copyright holder who authorizes use under this License of the Program or a work on which the Program is based. The work thus licensed is called the contributor's "contributor version".

A contributor's "essential patent claims" are all patent claims owned or controlled by the contributor, whether already acquired or hereafter acquired, that would be infringed by some manner, permitted by this License, of making, using, or selling its contributor version, but do not include claims that would be infringed only as a consequence of further modification of the contributor version. For purposes of this definition, "control" includes the right to grant patent sublicenses in a manner consistent with the requirements of this License.

Each contributor grants you a non-exclusive, worldwide, royalty-free patent license under the contributor's essential patent claims, to make, use, sell, offer for sale, import and otherwise run, modify and propagate the contents of its contributor version.

In the following three paragraphs, a "patent license" is any express agreement or commitment, however denominated, not to enforce a patent (such as an express permission to practice a patent or covenant not to sue for patent infringement). To "grant" such a patent license to a party means to make such an agreement or commitment not to enforce a patent against the party.

If you convey a covered work, knowingly relying on a patent license, and the Corresponding Source of the work is not available for anyone to copy, free of charge and under the terms of this License, through a publicly available network server or other readily accessible means, then you must either (1) cause the Corresponding Source to be so available, or (2) arrange to deprive yourself of the benefit of the patent license for this particular work, or (3) arrange, in a manner consistent with the requirements of this License, to extend the patent license to downstream recipients. "Knowingly relying" means you have actual knowledge that, but for the patent license, your conveying the covered work in a country, or your recipient's use of the covered work in a country, would infringe one or more identifiable patents in that country that you have reason to believe are valid.

If, pursuant to or in connection with a single transaction or arrangement, you convey, or propagate by procuring conveyance of, a covered work, and grant a patent license to some of the parties receiving the covered work authorizing them to use, propagate, modify or convey a specific copy of the covered work, then the patent license you grant is automatically extended to all recipients of the covered work and works based on it.

A patent license is "discriminatory" if it does not include within the scope of its coverage, prohibits the exercise of, or is conditioned on the non-exercise of one or more of the rights that are specifically granted under this License. You may not convey a covered work if you are a party to an arrangement with a third party that is in the business of distributing software, under which you make payment to the third party based on the extent of your activity of conveying the work, and under which the third party grants, to any of the parties who would receive the covered work from you, a discriminatory patent license (a) in connection with copies of the covered work conveyed by you (or copies made from those copies), or (b) primarily for and in connection with specific products or compilations that contain the covered work, unless you entered into that arrangement, or that patent license was granted, prior to 28 March 2007.

Nothing in this License shall be construed as excluding or limiting any implied license or other defenses to infringement that may otherwise be available to you under applicable patent law.

12. No Surrender of Others' Freedom.

If conditions are imposed on you (whether by court order, agreement or otherwise) that contradict the conditions of this License, they do not excuse you from the conditions of this License. If you cannot convey a covered work so as to satisfy simultaneously your obligations under this License and any other pertinent obligations, then as a consequence you may not convey it at all. For example, if you agree to terms that obligate you to collect a royalty for further conveying from those to whom you convey the Program, the only way you could satisfy both those terms and this License would be to refrain entirely from conveying the Program.

13. Use with the GNU Affero General Public License.

Notwithstanding any other provision of this License, you have permission to link or combine any covered work with a work licensed under version 3 of the GNU Affero General Public License into a single combined work, and to convey the resulting work. The terms of this License will continue to apply to the part which is the covered work, but the special requirements of the GNU Affero General Public License, section 13, concerning interaction through a network will apply to the combination as such.

14. Revised Versions of this License.

The Free Software Foundation may publish revised and/or new versions of the GNU General Public License from time to time. Such new versions will be similar in spirit to the present version, but may differ in detail to address new problems or concerns.

Each version is given a distinguishing version number. If the Program specifies that a certain numbered version of the GNU General Public License "or any later version" applies to it, you have the option of following the terms and conditions either of that numbered version or of any later version published by the Free Software Foundation. If the Program does not specify a version number of the GNU General Public License, you may choose any version ever published by the Free Software Foundation.

If the Program specifies that a proxy can decide which future versions of the GNU General Public License can be used, that proxy's public statement of acceptance of a version permanently authorizes you to choose that version for the Program.

Later license versions may give you additional or different permissions. However, no additional obligations are imposed on any author or copyright holder as a result of your choosing to follow a later version.

15. Disclaimer of Warranty.

THERE IS NO WARRANTY FOR THE PROGRAM, TO THE EXTENT PERMITTED BY APPLICABLE LAW. EXCEPT WHEN OTHERWISE STATED IN WRITING THE COPYRIGHT HOLDERS AND/OR OTHER PARTIES PROVIDE THE PROGRAM "AS IS" WITHOUT WARRANTY OF ANY KIND, EITHER EXPRESSED OR IMPLIED, INCLUDING, BUT NOT LIMITED TO, THE IMPLIED WARRANTIES OF MERCHANTABILITY AND FITNESS FOR A PARTICULAR PURPOSE. THE ENTIRE RISK AS TO THE QUALITY AND PERFORMANCE OF THE PROGRAM IS WITH YOU. SHOULD THE PROGRAM PROVE DEFECTIVE, YOU ASSUME THE COST OF ALL NECESSARY SERVICING, REPAIR OR CORRECTION.

16. Limitation of Liability.

IN NO EVENT UNLESS REQUIRED BY APPLICABLE LAW OR AGREED TO IN WRITING WILL ANY COPYRIGHT HOLDER, OR ANY OTHER PARTY WHO MODIFIES AND/OR CONVEYS THE PROGRAM AS PERMITTED ABOVE, BE LIABLE TO YOU FOR DAMAGES, INCLUDING ANY GENERAL, SPECIAL, INCIDENTAL OR CONSEQUENTIAL DAMAGES ARISING OUT OF THE USE OR INABILITY TO USE THE PROGRAM (INCLUDING BUT NOT LIMITED TO LOSS OF DATA OR DATA BEING RENDERED INACCURATE OR LOSSES SUSTAINED BY YOU OR THIRD PARTIES OR A FAILURE OF THE PROGRAM TO OPERATE WITH ANY OTHER PROGRAMS), EVEN IF SUCH HOLDER OR OTHER PARTY HAS BEEN ADVISED OF THE POSSIBILITY OF SUCH DAMAGES.

17. Interpretation of Sections 15 and 16.

If the disclaimer of warranty and limitation of liability provided above cannot be given local legal effect according to their terms, reviewing courts shall apply local law that most closely approximates an absolute waiver of all civil liability in connection with the Program, unless a warranty or assumption of liability accompanies a copy of the Program in return for a fee.

END OF TERMS AND CONDITIONS

How to Apply These Terms to Your New Programs

If you develop a new program, and you want it to be of the greatest possible use to the public, the best way to achieve this is to make it free software which everyone can redistribute and change under these terms.

To do so, attach the following notices to the program. It is safest to attach them to the start of each source file to most effectively state the exclusion of warranty; and each file should have at least the "copyright" line and a pointer to where the full notice is found.

\<one line to give the program's name and a brief idea of what it does.\>   
Copyright (C) \<year\>  \<name of author\>

This program is free software: you can redistribute it and/or modify it under the terms of the GNU General Public License as published by the Free Software Foundation, either version 3 of the License, or (at your option) any later version.

This program is distributed in the hope that it will be useful, but WITHOUT ANY WARRANTY; without even the implied warranty of MERCHANTABILITY or FITNESS FOR A PARTICULAR PURPOSE. See the GNU General Public License for more details.

You should have received a copy of the GNU General Public License along with this program. If not, see [https://www.gnu.org/licenses/](https://www.gnu.org/licenses/).

Also add information on how to contact you by electronic and paper mail.

If the program does terminal interaction, make it output a short notice like this when it starts in an interactive mode:

\<program\> Copyright (C) \<year\> \<name of author\>  
This program comes with ABSOLUTELY NO WARRANTY; for details type 'show w'. This is free software, and you are welcome to redistribute it under certain conditions; type 'show c' for details.

The hypothetical commands 'show w' and 'show c' should show the appropriate parts of the General Public License. Of course, your program's commands might be different; for a GUI interface, you would use an "about box".

You should also get your employer (if you work as a programmer) or school, if any, to sign a "copyright disclaimer" for the program, if necessary. For more information on this, and how to apply and follow the GNU GPL, see [https://www.gnu.org/licenses/](https://www.gnu.org/licenses/).

The GNU General Public License does not permit incorporating your program into proprietary programs. If your program is a subroutine library, you may consider it more useful to permit linking proprietary applications with the library. If this is what you want to do, use the GNU Lesser General Public License instead of this License. But first, please read [https://www.gnu.org/licenses/why-not-lgpl.html](https://www.gnu.org/licenses/why-not-lgpl.html).

---

## **MIT-CMU License (HPND)**

The following components are licensed under the MIT-CMU License (HPND), reproduced below:

**Pillow 11.3.0**, Copyright © 1997-2011 by Secret Labs AB, Copyright © 1995-2011 by Fredrik Lundh and contributors, Copyright © 2010 by Jeffrey A. Clark and contributors

**License Text:**

By obtaining, using, and/or copying this software and/or its associated documentation, you agree that you have read, understood, and will comply with the following terms and conditions:

Permission to use, copy, modify and distribute this software and its documentation for any purpose and without fee is hereby granted, provided that the above copyright notice appears in all copies, and that both that copyright notice and this permission notice appear in supporting documentation, and that the name of Secret Labs AB or the author not be used in advertising or publicity pertaining to distribution of the software without specific, written prior permission.

SECRET LABS AB AND THE AUTHOR DISCLAIMS ALL WARRANTIES WITH REGARD TO THIS SOFTWARE, INCLUDING ALL IMPLIED WARRANTIES OF MERCHANTABILITY AND FITNESS. IN NO EVENT SHALL SECRET LABS AB OR THE AUTHOR BE LIABLE FOR ANY SPECIAL, INDIRECT OR CONSEQUENTIAL DAMAGES OR ANY DAMAGES WHATSOEVER RESULTING FROM LOSS OF USE, DATA OR PROFITS, WHETHER IN AN ACTION OF CONTRACT, NEGLIGENCE OR OTHER TORTIOUS ACTION, ARISING OUT OF OR IN CONNECTION WITH THE USE OR PERFORMANCE OF THIS SOFTWARE.

---

## **SIL Open Font License v1.1**

The following fonts are licensed under the SIL Open Font License v1.1, reproduced below:

**Arsenal SC**, Copyright 2012 The Arsenal Project Authors ([andrij.design@gmail.com](mailto:andrij.design@gmail.com))

**Big Shoulders**, Copyright 2019 The Big Shoulders Project Authors ([https://github.com/xotypeco/big_shoulders](https://github.com/xotypeco/big_shoulders))

**Boldonse**, Copyright 2024 The Boldonse Project Authors ([https://github.com/googlefonts/boldonse](https://github.com/googlefonts/boldonse))

**Bricolage Grotesque**, Copyright 2022 The Bricolage Grotesque Project Authors ([https://github.com/ateliertriay/bricolage](https://github.com/ateliertriay/bricolage))

**Crimson Pro**, Copyright 2018 The Crimson Pro Project Authors ([https://github.com/Fonthausen/CrimsonPro](https://github.com/Fonthausen/CrimsonPro))

**DM Mono**, Copyright 2020 The DM Mono Project Authors ([https://www.github.com/googlefonts/dm-mono](https://www.github.com/googlefonts/dm-mono))

**Erica One**, Copyright (c) 2011 by LatinoType Limitada ([luciano@latinotype.com](mailto:luciano@latinotype.com)), with Reserved Font Name "Erica One"

**Geist Mono**, Copyright 2024 The Geist Project Authors ([https://github.com/vercel/geist-font.git](https://github.com/vercel/geist-font.git))

**Gloock**, Copyright 2022 The Gloock Project Authors ([https://github.com/duartp/gloock](https://github.com/duartp/gloock))

**IBM Plex Mono**, Copyright © 2017 IBM Corp., with Reserved Font Name "Plex"

**Instrument Sans**, Copyright 2022 The Instrument Sans Project Authors ([https://github.com/Instrument/instrument-sans](https://github.com/Instrument/instrument-sans))

**Italiana**, Copyright (c) 2011, Santiago Orozco ([hi@typemade.mx](mailto:hi@typemade.mx)), with Reserved Font Name "Italiana"

**JetBrains Mono**, Copyright 2020 The JetBrains Mono Project Authors ([https://github.com/JetBrains/JetBrainsMono](https://github.com/JetBrains/JetBrainsMono))

**Jura**, Copyright 2019 The Jura Project Authors ([https://github.com/ossobuffo/jura](https://github.com/ossobuffo/jura))

**Libre Baskerville**, Copyright 2012 The Libre Baskerville Project Authors ([https://github.com/impallari/Libre-Baskerville](https://github.com/impallari/Libre-Baskerville)), with Reserved Font Name "Libre Baskerville"

**Lora**, Copyright 2011 The Lora Project Authors ([https://github.com/cyrealtype/Lora-Cyrillic](https://github.com/cyrealtype/Lora-Cyrillic)), with Reserved Font Name "Lora"

**National Park**, Copyright 2025 The National Park Project Authors ([https://github.com/benhoepner/National-Park](https://github.com/benhoepner/National-Park))

**Nothing You Could Do**, Copyright (c) 2010, Kimberly Geswein (kimberlygeswein.com)

**Outfit**, Copyright 2021 The Outfit Project Authors ([https://github.com/Outfitio/Outfit-Fonts](https://github.com/Outfitio/Outfit-Fonts))

**Pixelify Sans**, Copyright 2021 The Pixelify Sans Project Authors ([https://github.com/eifetx/Pixelify-Sans](https://github.com/eifetx/Pixelify-Sans))

**Poiret One**, Copyright (c) 2011, Denis Masharov ([denis.masharov@gmail.com](mailto:denis.masharov@gmail.com))

**Red Hat Mono**, Copyright 2024 The Red Hat Project Authors ([https://github.com/RedHatOfficial/RedHatFont](https://github.com/RedHatOfficial/RedHatFont))

**Silkscreen**, Copyright 2001 The Silkscreen Project Authors ([https://github.com/googlefonts/silkscreen](https://github.com/googlefonts/silkscreen))

**Smooch Sans**, Copyright 2016 The Smooch Sans Project Authors ([https://github.com/googlefonts/smooch-sans](https://github.com/googlefonts/smooch-sans))

**Tektur**, Copyright 2023 The Tektur Project Authors ([https://www.github.com/hyvyys/Tektur](https://www.github.com/hyvyys/Tektur))

**Work Sans**, Copyright 2019 The Work Sans Project Authors ([https://github.com/weiweihuanghuang/Work-Sans](https://github.com/weiweihuanghuang/Work-Sans))

**Young Serif**, Copyright 2023 The Young Serif Project Authors ([https://github.com/noirblancrouge/YoungSerif](https://github.com/noirblancrouge/YoungSerif))

**License Text:**

SIL OPEN FONT LICENSE Version 1.1 - 26 February 2007

PREAMBLE

The goals of the Open Font License (OFL) are to stimulate worldwide development of collaborative font projects, to support the font creation efforts of academic and linguistic communities, and to provide a free and open framework in which fonts may be shared and improved in partnership with others.

The OFL allows the licensed fonts to be used, studied, modified and redistributed freely as long as they are not sold by themselves. The fonts, including any derivative works, can be bundled, embedded, redistributed and/or sold with any software provided that any reserved names are not used by derivative works. The fonts and derivatives, however, cannot be released under any other type of license. The requirement for fonts to remain under this license does not apply to any document created using the fonts or their derivatives.

DEFINITIONS

"Font Software" refers to the set of files released by the Copyright Holder(s) under this license and clearly marked as such. This may include source files, build scripts and documentation.

"Reserved Font Name" refers to any names specified as such after the copyright statement(s).

"Original Version" refers to the collection of Font Software components as distributed by the Copyright Holder(s).

"Modified Version" refers to any derivative made by adding to, deleting, or substituting \-- in part or in whole \-- any of the components of the Original Version, by changing formats or by porting the Font Software to a new environment.

"Author" refers to any designer, engineer, programmer, technical writer or other person who contributed to the Font Software.

PERMISSION & CONDITIONS

Permission is hereby granted, free of charge, to any person obtaining a copy of the Font Software, to use, study, copy, merge, embed, modify, redistribute, and sell modified and unmodified copies of the Font Software, subject to the following conditions:

1) Neither the Font Software nor any of its individual components, in Original or Modified Versions, may be sold by itself.  
     
2) Original or Modified Versions of the Font Software may be bundled, redistributed and/or sold with any software, provided that each copy contains the above copyright notice and this license. These can be included either as stand-alone text files, human-readable headers or in the appropriate machine-readable metadata fields within text or binary files as long as those fields can be easily viewed by the user.  
     
3) No Modified Version of the Font Software may use the Reserved Font Name(s) unless explicit written permission is granted by the corresponding Copyright Holder. This restriction only applies to the primary font name as presented to the users.  
     
4) The name(s) of the Copyright Holder(s) or the Author(s) of the Font Software shall not be used to promote, endorse or advertise any Modified Version, except to acknowledge the contribution(s) of the Copyright Holder(s) and the Author(s) or with their explicit written permission.  
     
5) The Font Software, modified or unmodified, in part or in whole, must be distributed entirely under this license, and must not be distributed under any other license. The requirement for fonts to remain under this license does not apply to any document created using the Font Software.

TERMINATION

This license becomes null and void if any of the above conditions are not met.

DISCLAIMER

THE FONT SOFTWARE IS PROVIDED "AS IS", WITHOUT WARRANTY OF ANY KIND, EXPRESS OR IMPLIED, INCLUDING BUT NOT LIMITED TO ANY WARRANTIES OF MERCHANTABILITY, FITNESS FOR A PARTICULAR PURPOSE AND NONINFRINGEMENT OF COPYRIGHT, PATENT, TRADEMARK, OR OTHER RIGHT. IN NO EVENT SHALL THE COPYRIGHT HOLDER BE LIABLE FOR ANY CLAIM, DAMAGES OR OTHER LIABILITY, INCLUDING ANY GENERAL, SPECIAL, INDIRECT, INCIDENTAL, OR CONSEQUENTIAL DAMAGES, WHETHER IN AN ACTION OF CONTRACT, TORT OR OTHERWISE, ARISING FROM, OUT OF THE USE OR INABILITY TO USE THE FONT SOFTWARE OR FROM OTHER DEALINGS IN THE FONT SOFTWARE.  